# Authorization Server Discovery
Source: https://modelcontextprotocol.io/specification/2026-07-28/basic/authorization/authorization-server-discovery

This document describes how MCP servers advertise their associated authorization servers
to MCP clients, and how MCP clients discover authorization server endpoints and supported
capabilities.

## Authorization Server Location

MCP servers **MUST** implement the OAuth 2.0 Protected Resource Metadata ([RFC9728](https://datatracker.ietf.org/doc/html/rfc9728))
specification to indicate the locations of authorization servers. The Protected Resource Metadata document returned by the MCP server **MUST** include
the `authorization_servers` field containing at least one authorization server.
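
As a non-normative illustration, the sketch below shows one way a client might enforce this requirement when reading the document. The function name `parse_authorization_servers` and the sample document are assumptions for this example, and other RFC9728 checks (such as validating the `resource` value) are left out.

```python
import json


def parse_authorization_servers(body: str) -> list[str]:
    """Hypothetical helper: extract `authorization_servers` from a metadata document."""
    metadata = json.loads(body)
    servers = metadata.get("authorization_servers")
    # MCP requires the field to be present with at least one entry.
    if not isinstance(servers, list) or not servers:
        raise ValueError("authorization_servers must list at least one server")
    if not all(isinstance(server, str) for server in servers):
        raise ValueError("authorization_servers entries must be strings")
    return servers


# Assumed sample document, for illustration only.
SAMPLE = json.dumps({
    "resource": "https://example.com/public/mcp",
    "authorization_servers": ["https://auth.example.com/tenant1"],
})

print(parse_authorization_servers(SAMPLE))  # ['https://auth.example.com/tenant1']
```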

The specific use of `authorization_servers` is beyond the scope of this specification; implementers should consult
OAuth 2.0 Protected Resource Metadata ([RFC9728](https://datatracker.ietf.org/doc/html/rfc9728)) for
guidance on implementation details.

A Protected Resource Metadata document can list multiple
authorization servers. The MCP client is responsible for
selecting which authorization server to use, following the
guidelines in
[RFC9728 Section 7.6 "Authorization Servers"](https://datatracker.ietf.org/doc/html/rfc9728#name-authorization-servers).
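
This specification does not prescribe a selection algorithm. One possible policy, sketched here purely as an assumption, is to intersect the advertised list with an ordered allowlist configured on the client. The function name, the `trusted` parameter, and the tenant URLs other than `tenant1` are hypothetical.

```python
def select_authorization_server(advertised: list[str], trusted: list[str]) -> str:
    """Hypothetical policy: pick the most preferred trusted server that is advertised."""
    # Assumption: `trusted` is ordered from most to least preferred.
    for issuer in trusted:
        if issuer in advertised:
            return issuer
    # Refuse to proceed rather than use a server the client has not approved.
    raise LookupError("no advertised authorization server is trusted")


advertised = ["https://auth.example.com/tenant1", "https://auth.example.com/tenant2"]
trusted = ["https://auth.example.com/tenant2"]  # assumed client configuration

print(select_authorization_server(advertised, trusted))  # https://auth.example.com/tenant2
```

Iterating over the client's list rather than the server's keeps the choice under the client's control regardless of the order the server advertises.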

When multiple authorization servers are listed in `authorization_servers`, each is an
independent OAuth 2.0 authorization server. Consistent with
[RFC 6749 Section 2.2](https://datatracker.ietf.org/doc/html/rfc6749#section-2.2), client
identifiers are unique to the authorization server that issued them. Clients **MUST** maintain
separate registration state (client credentials, tokens) per authorization server and
**MUST NOT** assume that credentials valid for one authorization server will be accepted by
another. See
[Authorization Server Binding](/specification/2026-07-28/basic/authorization/client-registration#authorization-server-binding)
for the requirements on associating client credentials with the authorization server that issued them.
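
A minimal sketch of per-server registration state, assuming an in-memory store keyed by issuer identifier. The `Registration` and `RegistrationStore` types, their fields, and the sample values are hypothetical; a real client would also need persistent, protected storage.

```python
from dataclasses import dataclass
from typing import Optional


@dataclass
class Registration:
    """Hypothetical record of state issued by a single authorization server."""
    client_id: str
    client_secret: Optional[str] = None
    access_token: Optional[str] = None


class RegistrationStore:
    """Hypothetical store that never shares state across authorization servers."""

    def __init__(self) -> None:
        self._by_issuer: dict[str, Registration] = {}

    def save(self, issuer: str, registration: Registration) -> None:
        self._by_issuer[issuer] = registration

    def lookup(self, issuer: str) -> Optional[Registration]:
        # Exact match only: an unknown issuer yields None, never another issuer's state.
        return self._by_issuer.get(issuer)


store = RegistrationStore()
store.save("https://auth.example.com/tenant1", Registration(client_id="client-a"))

print(store.lookup("https://auth.example.com/tenant2"))  # None
```

A `None` result signals that the client holds no credentials for that authorization server and has to obtain them before requesting tokens from it.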

## Protected Resource Metadata Discovery Requirements

MCP servers **MUST** implement one of the following discovery mechanisms to provide authorization server location information to MCP clients:

1. **WWW-Authenticate Header**: Include the resource metadata URL in the `WWW-Authenticate` HTTP header under `resource_metadata` when returning `401 Unauthorized` responses, as described in [RFC9728 Section 5.1](https://datatracker.ietf.org/doc/html/rfc9728#name-www-authenticate-response).

2. **Well-Known URI**: Serve metadata at a well-known URI as specified in [RFC9728](https://datatracker.ietf.org/doc/html/rfc9728). This can be either:
   * At the path of the server's MCP endpoint: a server whose endpoint is `https://example.com/public/mcp` could host metadata at `https://example.com/.well-known/oauth-protected-resource/public/mcp`
   * At the root: `https://example.com/.well-known/oauth-protected-resource`
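
The two well-known locations can be derived from the MCP endpoint URL roughly as follows. This is a sketch under the assumption that the endpoint has no query component; the function name is hypothetical.

```python
from urllib.parse import urlsplit


def resource_metadata_urls(endpoint: str) -> list[str]:
    """Hypothetical helper: list well-known metadata URLs, path-specific first."""
    # Assumption: `endpoint` has no query component.
    parts = urlsplit(endpoint)
    root = f"{parts.scheme}://{parts.netloc}/.well-known/oauth-protected-resource"
    if parts.path in ("", "/"):
        # The server is at the root, so only one location applies.
        return [root]
    # The well-known segment goes between the host and the endpoint path.
    return [root + parts.path, root]


for url in resource_metadata_urls("https://example.com/public/mcp"):
    print(url)
# https://example.com/.well-known/oauth-protected-resource/public/mcp
# https://example.com/.well-known/oauth-protected-resource
```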

MCP clients **MUST** support both discovery mechanisms and use the resource metadata URL from the parsed `WWW-Authenticate` headers when present. When no such URL is present, clients **MUST** fall back to constructing and requesting the well-known URIs in the order listed above.
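
The precedence rule might look like the following sketch. The `fetch` callable stands in for an HTTP client and is assumed to return parsed JSON on success and `None` otherwise; the function name, its parameters, and the sample documents are hypothetical.

```python
from typing import Callable, Optional

# Assumption: returns parsed JSON on success, None when nothing is served at the URL.
Fetch = Callable[[str], Optional[dict]]


def locate_resource_metadata(
    header_url: Optional[str], well_known_urls: list[str], fetch: Fetch
) -> dict:
    """Hypothetical helper: prefer the header URL, otherwise probe well-known URIs."""
    # Well-known URIs are probed only when the header did not supply a URL.
    candidates = [header_url] if header_url else well_known_urls
    for url in candidates:
        metadata = fetch(url)
        if metadata is not None:
            return metadata
    raise LookupError("protected resource metadata not found")


ROOT = "https://example.com/.well-known/oauth-protected-resource"
# Assumed server state: metadata is served only at the root location.
documents = {ROOT: {"authorization_servers": ["https://auth.example.com"]}}

found = locate_resource_metadata(None, [ROOT + "/public/mcp", ROOT], documents.get)
print(found["authorization_servers"])  # ['https://auth.example.com']
```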

MCP clients **MUST** be able to parse `WWW-Authenticate` headers and respond appropriately to `HTTP 401 Unauthorized` responses from the MCP server.
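
A simplified parser, assuming the header carries a single `Bearer` challenge. HTTP allows several challenges in one header, which this regex-based sketch does not handle. The function name and the sample header are hypothetical.

```python
import re

# Matches name=token or name="quoted string" (with backslash escapes).
_PARAM = re.compile(r'([\w.-]+)\s*=\s*(?:"((?:[^"\\]|\\.)*)"|([^\s,]+))')


def parse_bearer_challenge(header: str) -> dict[str, str]:
    """Hypothetical helper: return the parameters of a single Bearer challenge."""
    # Assumption: the header contains exactly one challenge.
    scheme, _, rest = header.strip().partition(" ")
    if scheme.lower() != "bearer":
        return {}
    params = {}
    for match in _PARAM.finditer(rest):
        name, quoted, token = match.groups()
        # Remove backslash escapes from quoted values; tokens are used as-is.
        value = re.sub(r"\\(.)", r"\1", quoted) if quoted is not None else token
        # Parameter names are case-insensitive, so normalize them.
        params[name.lower()] = value
    return params


header = (
    'Bearer error="invalid_token", '
    'resource_metadata="https://example.com/.well-known/oauth-protected-resource"'
)
print(parse_bearer_challenge(header).get("resource_metadata"))
# https://example.com/.well-known/oauth-protected-resource
```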

Servers can also include a `scope` parameter in the `WWW-Authenticate` challenge to indicate the
scopes required for accessing the resource; the scope semantics and the associated client behavior
are defined in the [Scope Selection Strategy](/specification/2026-07-28/basic/authorization#scope-selection-strategy) section.
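
On the server side, a challenge carrying both parameters could be assembled as in this sketch. The function name and the scope values `files:read` and `files:write` are assumptions for illustration, and the URL is assumed to contain no quotes or backslashes that would need escaping.

```python
from typing import Sequence


def build_challenge(resource_metadata_url: str, scopes: Sequence[str] = ()) -> str:
    """Hypothetical helper: build a WWW-Authenticate value for a 401 response."""
    # Assumption: values contain no quotes or backslashes, so no escaping is done.
    params = [f'resource_metadata="{resource_metadata_url}"']
    if scopes:
        # OAuth scopes are sent as one space-delimited string.
        params.append('scope="' + " ".join(scopes) + '"')
    return "Bearer " + ", ".join(params)


challenge = build_challenge(
    "https://example.com/.well-known/oauth-protected-resource",
    ["files:read", "files:write"],  # hypothetical scope names
)
print(challenge)
```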

## Authorization Server Metadata Discovery

MCP uses the default `oauth-authorization-server` well-known URI
suffix defined in
[RFC 8414 Section 3.1](https://datatracker.ietf.org/doc/html/rfc8414#section-3.1)
for authorization server metadata discovery. MCP does not define
an application-specific well-known URI suffix.

To handle different issuer URL formats and ensure
interoperability with both OAuth 2.0 Authorization Server
Metadata and OpenID Connect Discovery 1.0 specifications, MCP
clients **MUST** attempt multiple well-known endpoints when
discovering authorization server metadata.

The discovery approach is based on
[RFC 8414 Section 3.1 "Authorization Server Metadata Request"](https://datatracker.ietf.org/doc/html/rfc8414#section-3.1)
for OAuth 2.0 Authorization Server Metadata discovery and
[RFC 8414 Section 5 "Compatibility Notes"](https://datatracker.ietf.org/doc/html/rfc8414#section-5)
for OpenID Connect Discovery 1.0 interoperability.

For issuer URLs with path components
(e.g., `https://auth.example.com/tenant1`), clients **MUST**
try endpoints in the following priority order:

1. OAuth 2.0 Authorization Server Metadata with path insertion:
   `https://auth.example.com/.well-known/oauth-authorization-server/tenant1`
2. OpenID Connect Discovery 1.0 with path insertion:
   `https://auth.example.com/.well-known/openid-configuration/tenant1`
3. OpenID Connect Discovery 1.0 with path appending:
   `https://auth.example.com/tenant1/.well-known/openid-configuration`

For issuer URLs without path components
(e.g., `https://auth.example.com`), clients **MUST** try:

1. OAuth 2.0 Authorization Server Metadata:
   `https://auth.example.com/.well-known/oauth-authorization-server`
2. OpenID Connect Discovery 1.0:
   `https://auth.example.com/.well-known/openid-configuration`
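
Both cases can be expressed as a single function that returns candidate URLs in the order listed. This is a non-normative sketch with a hypothetical function name; it removes a trailing `/` from the issuer path before building URLs, as RFC 8414 Section 3.1 describes.

```python
from urllib.parse import urlsplit


def authorization_server_metadata_urls(issuer: str) -> list[str]:
    """Hypothetical helper: list metadata endpoints in priority order."""
    parts = urlsplit(issuer)
    origin = f"{parts.scheme}://{parts.netloc}"
    path = parts.path.rstrip("/")
    # Path insertion; with an empty path these are the two root-level endpoints.
    urls = [
        f"{origin}/.well-known/oauth-authorization-server{path}",
        f"{origin}/.well-known/openid-configuration{path}",
    ]
    if path:
        # Path appending is a distinct URL only when the issuer has a path.
        urls.append(f"{origin}{path}/.well-known/openid-configuration")
    return urls


for url in authorization_server_metadata_urls("https://auth.example.com/tenant1"):
    print(url)
# https://auth.example.com/.well-known/oauth-authorization-server/tenant1
# https://auth.example.com/.well-known/openid-configuration/tenant1
# https://auth.example.com/tenant1/.well-known/openid-configuration
```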

After retrieving a metadata document, MCP clients **MUST** validate it as required by [RFC8414 Section 3.3](https://datatracker.ietf.org/doc/html/rfc8414#section-3.3) or [OpenID Connect Discovery Section 4.3](https://openid.net/specs/openid-connect-discovery-1_0.html#ProviderConfigurationValidation): the `issuer` value in the document **MUST** be identical to the issuer identifier used to construct the well-known URL. If they differ, the client **MUST NOT** use the metadata. For example, a document fetched from `https://attacker.example/.well-known/oauth-authorization-server` that contains `"issuer": "https://honest.example"` **MUST** be rejected.
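
A minimal sketch of the issuer check, assuming the document has already been parsed from JSON into a dictionary. The function name is hypothetical, and raising an exception is just one way to ensure the rejected metadata is never used.

```python
def validate_issuer(expected_issuer: str, metadata: dict) -> dict:
    """Hypothetical helper: return metadata only if its issuer matches exactly."""
    # Plain string comparison: no case folding or trailing-slash normalization.
    if metadata.get("issuer") != expected_issuer:
        raise ValueError("issuer mismatch: metadata must not be used")
    return metadata


# The attack described above: attacker.example claims to be honest.example.
try:
    validate_issuer("https://attacker.example", {"issuer": "https://honest.example"})
except ValueError as error:
    print(error)  # issuer mismatch: metadata must not be used
```

Because the values must be identical, `https://honest.example/` does not match `https://honest.example`, so the client should compare against the issuer identifier exactly as it received it.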

## Sequence Diagram

The following diagram outlines an example flow:

```mermaid
sequenceDiagram
    participant C as Client
    participant M as MCP Server (Resource Server)
    participant A as Authorization Server

    Note over C: Attempt unauthenticated MCP request
    C->>M: MCP request without token
    M-->>C: HTTP 401 Unauthorized (may include WWW-Authenticate header)

    alt Header includes resource_metadata
        Note over C: Extract resource_metadata URL from header
        C->>M: GET resource_metadata URI
        M-->>C: Resource metadata with authorization server URL
    else No resource_metadata in header
        Note over C: Fallback to well-known URI probing
        Note over M: _Not applicable if the MCP server is at the root_
        C->>M: GET /.well-known/oauth-protected-resource/mcp
        alt Sub-path metadata found
            M-->>C: Resource metadata with authorization server URL
        else Sub-path not found
            C->>M: GET /.well-known/oauth-protected-resource
            alt Root metadata found
                M-->>C: Resource metadata with authorization server URL
            else Root metadata not found
                Note over C: Abort or use pre-configured values
            end
        end
    end

    Note over C: Validate RS metadata,<br />build AS metadata URL

    C->>A: GET Authorization server metadata endpoint
    Note over C,A: Try OAuth 2.0 and OpenID Connect<br/>discovery endpoints in priority order
    A-->>C: Authorization server metadata

    Note over C,A: OAuth 2.1 authorization flow happens here

    C->>A: Token request
    A-->>C: Access token

    C->>M: MCP request with access token
    M-->>C: MCP response
    Note over C,M: MCP communication continues with valid token
```