# Client Registration
Source: https://modelcontextprotocol.io/specification/2026-07-28/basic/authorization/client-registration

MCP supports three client registration mechanisms. Choose based on your scenario:

* **[Client ID Metadata Documents](#client-id-metadata-documents)**: When client and server have no prior relationship (most common)
* **[Pre-registration](#pre-registration)**: When client and server have an existing relationship
* **[Dynamic Client Registration](#dynamic-client-registration)**: For backwards compatibility or specific requirements

Clients supporting all options **SHOULD** use the following priority order:

1. Use pre-registered client information for the server if the client has it available
2. Use Client ID Metadata Documents if the Authorization Server indicates that it supports them (via `client_id_metadata_document_supported` in OAuth Authorization Server Metadata)
3. Use Dynamic Client Registration as a fallback if the Authorization Server supports it (via `registration_endpoint` in OAuth Authorization Server Metadata)
4. Prompt the user to enter the client information if no other option is available
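
The priority order above can be sketched as a single decision function. This is a non-normative sketch that assumes the authorization server metadata has already been fetched and parsed; the function name and the returned labels are hypothetical.

```python
from typing import Any, Mapping, Optional


def choose_registration(
    as_metadata: Mapping[str, Any],
    preregistered_client_id: Optional[str] = None,
) -> str:
    """Hypothetical helper: return an illustrative label for the mechanism to use."""
    # 1. Pre-registered client information wins when the client has it.
    if preregistered_client_id:
        return "pre-registered"
    # 2. The server explicitly advertises Client ID Metadata Document support.
    if as_metadata.get("client_id_metadata_document_supported") is True:
        return "client-id-metadata-document"
    # 3. The server exposes a Dynamic Client Registration endpoint.
    if as_metadata.get("registration_endpoint"):
        return "dynamic-client-registration"
    # 4. Nothing automatic is available, so the user has to supply the details.
    return "prompt-user"
```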

## Client ID Metadata Documents

MCP clients and authorization servers **SHOULD** support OAuth Client ID Metadata Documents as specified in
[OAuth Client ID Metadata Document](https://datatracker.ietf.org/doc/html/draft-ietf-oauth-client-id-metadata-document-00)
for client registration.

With this approach, a client uses an HTTPS URL as its client identifier, and that URL points to a JSON document
containing the client's metadata. It addresses the common MCP scenario where servers and clients have
no pre-existing relationship.

### Implementation Requirements

MCP implementations supporting Client ID Metadata Documents **MUST** follow the requirements specified in
[OAuth Client ID Metadata Document](https://datatracker.ietf.org/doc/html/draft-ietf-oauth-client-id-metadata-document-00).
Key requirements include:

**For MCP Clients:**

* Clients **MUST** host their metadata document at an HTTPS URL following RFC requirements
* The `client_id` URL **MUST** use the "https" scheme and contain a path component, e.g. `https://example.com/client.json`
* The metadata document **MUST** include at least the following properties: `client_id`, `client_name`, `redirect_uris`
* Clients **MUST** ensure the `client_id` value in the metadata matches the document URL exactly
* Clients **MAY** use `private_key_jwt` for client authentication (e.g., for requests to the token endpoint) with appropriate JWKS configuration as described in [Section 6.2 of Client ID Metadata Document](https://www.ietf.org/archive/id/draft-ietf-oauth-client-id-metadata-document-00.html#section-6.2)
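
A client can check the **MUST** items in this list before publishing its document. The following non-normative sketch covers only those items, not every rule in the draft; the function name and messages are hypothetical, and treating a bare `/` as "no path" is a conservative assumption.

```python
from typing import Any, List, Mapping
from urllib.parse import urlsplit

REQUIRED_FIELDS = ("client_id", "client_name", "redirect_uris")


def check_client_metadata(document_url: str, metadata: Mapping[str, Any]) -> List[str]:
    """Hypothetical pre-publish check: return the problems found (empty if none)."""
    problems = []
    parts = urlsplit(document_url)
    if parts.scheme != "https":
        problems.append("URL must use the https scheme")
    # Assumption: a bare "/" is rejected along with an empty path.
    if parts.path in ("", "/"):
        problems.append("URL must contain a path component")
    for field in REQUIRED_FIELDS:
        if field not in metadata:
            problems.append(f"missing required property: {field}")
    # Plain string comparison, with no URL normalization.
    if metadata.get("client_id") != document_url:
        problems.append("client_id must match the document URL exactly")
    return problems
```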

**For Authorization Servers:**

* **SHOULD** fetch the metadata document when encountering a URL-formatted `client_id`
* **MUST** validate that the fetched document's `client_id` matches the URL exactly
* **SHOULD** cache metadata respecting HTTP cache headers
* **MUST** validate redirect URIs presented in an authorization request against those in the metadata document
* **MUST** validate that the document is valid JSON and contains the required fields
* **SHOULD** follow the security considerations in [Section 6 of Client ID Metadata Document](https://www.ietf.org/archive/id/draft-ietf-oauth-client-id-metadata-document-00.html#section-6) and in [Client ID Metadata Document Security](/specification/2026-07-28/basic/authorization/security-considerations#client-id-metadata-document-security)
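
The server-side validation and caching rules might look like the following non-normative sketch. It assumes the document has already been fetched and leaves out the fetch itself, where the security considerations linked above apply. The function and exception names are hypothetical.

```python
import json
from typing import Any, Dict

REQUIRED_FIELDS = ("client_id", "client_name", "redirect_uris")


class InvalidClientMetadata(Exception):
    """Hypothetical error raised when a fetched document fails validation."""


def validate_document(client_id: str, body: bytes, redirect_uri: str) -> Dict[str, Any]:
    """Validate a fetched document against the authorization request values."""
    try:
        document = json.loads(body)
    except ValueError as exc:  # covers malformed JSON and undecodable bytes
        raise InvalidClientMetadata("document is not valid JSON") from exc
    if not isinstance(document, dict):
        raise InvalidClientMetadata("document must be a JSON object")
    missing = [field for field in REQUIRED_FIELDS if field not in document]
    if missing:
        raise InvalidClientMetadata(f"missing fields: {', '.join(missing)}")
    if document["client_id"] != client_id:
        raise InvalidClientMetadata("client_id does not match the URL")
    allowed = document["redirect_uris"]
    # The list check prevents `in` from doing a substring match on a string.
    # Assumption: exact matching only, with no loopback port exception.
    if not isinstance(allowed, list) or redirect_uri not in allowed:
        raise InvalidClientMetadata("redirect_uri is not listed in the document")
    return document


def cache_ttl(cache_control: str) -> int:
    """Seconds the document may be reused without refetching (0 means refetch).

    Simplification: only Cache-Control is read; Age, Expires, and ETag are ignored.
    """
    directives = [item.strip().lower() for item in cache_control.split(",")]
    if "no-store" in directives or "no-cache" in directives:
        return 0
    for directive in directives:
        name, _, value = directive.partition("=")
        if name == "max-age" and value.isdecimal():
            return int(value)
    return 0
```

Exact matching keeps the sketch short. A server that follows RFC 8252 for native apps would also accept any port on loopback IP redirect URIs.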

### Example Metadata Document

```json theme={null}
{
  "client_id": "https://app.example.com/oauth/client-metadata.json",
  "client_name": "Example MCP Client",
  "client_uri": "https://app.example.com",
  "logo_uri": "https://app.example.com/logo.png",
  "redirect_uris": [
    "http://127.0.0.1:3000/callback",
    "http://localhost:3000/callback"
  ],
  "application_type": "native",
  "grant_types": ["authorization_code"],
  "response_types": ["code"],
  "token_endpoint_auth_method": "none"
}
```
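
One way to host such a document is a small WSGI application. This non-normative sketch serves a trimmed copy of the example; it assumes that a reverse proxy terminates TLS for `app.example.com`, and the one-hour cache lifetime is an arbitrary choice.

```python
import json

METADATA_PATH = "/oauth/client-metadata.json"
METADATA = {
    # Built from the served path so the value matches the document URL exactly.
    "client_id": "https://app.example.com" + METADATA_PATH,
    "client_name": "Example MCP Client",
    "redirect_uris": ["http://localhost:3000/callback"],
}


def app(environ, start_response):
    """Hypothetical WSGI app; assumes HTTPS is handled by a proxy in front of it."""
    if environ.get("PATH_INFO") != METADATA_PATH:
        start_response("404 Not Found", [("Content-Type", "text/plain")])
        return [b"not found"]
    body = json.dumps(METADATA).encode("utf-8")
    start_response("200 OK", [
        ("Content-Type", "application/json"),
        ("Content-Length", str(len(body))),
        ("Cache-Control", "max-age=3600"),  # assumed lifetime, not mandated
    ])
    return [body]
```

A shorter `max-age` lets changes such as new `redirect_uris` reach authorization servers sooner, at the cost of more frequent fetches.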

### Client ID Metadata Documents Flow

The following diagram illustrates the complete flow when using Client ID Metadata Documents:

```mermaid theme={null}
sequenceDiagram
    participant User
    participant Client as MCP Client
    participant Server as Authorization Server
    participant Metadata as Metadata Endpoint<br/>(Client's HTTPS URL)
    participant Resource as MCP Server

    Note over Client,Metadata: Client hosts metadata at<br/>https://app.example.com/oauth/client-metadata.json

    User->>Client: Initiates connection to MCP Server
    Client->>Server: Authorization Request<br/>client_id=https://app.example.com/oauth/client-metadata.json<br/>redirect_uri=http://localhost:3000/callback

    Server->>User: Authentication prompt
    User->>Server: Provides credentials
    Note over Server: Authenticates user

    Note over Server: Detects URL-formatted client_id

    Server->>Metadata: GET https://app.example.com/oauth/client-metadata.json
    Metadata-->>Server: JSON Metadata Document<br/>{client_id, client_name, redirect_uris, ...}

    Note over Server: Validates:<br/>1. client_id matches URL<br/>2. redirect_uri in allowed list<br/>3. Document structure valid<br/>4. (Optional) Domain allowed via trust policy

    alt Validation Success
        Server->>User: Display consent page with client_name
        User->>Server: Approves access
        Server->>Client: Authorization code via redirect_uri
        Client->>Server: Exchange code for token<br/>client_id=https://app.example.com/oauth/client-metadata.json
        Server-->>Client: Access token
        Client->>Resource: MCP requests with access token
        Resource-->>Client: MCP responses
    else Validation Failure
        Server->>User: Error response<br/>error=invalid_client or invalid_request
    end

    Note over Server: Cache metadata for future requests<br/>(respecting HTTP cache headers)
```
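
The two client requests in the diagram carry the metadata URL as an ordinary `client_id` parameter, percent-encoded like any other value. The following non-normative sketch builds both requests. The function names are hypothetical, `state` and PKCE (`S256`) are added even though the diagram does not show them, and other parameters the authorization flow may need are left out.

```python
import base64
import hashlib
from urllib.parse import urlencode

CLIENT_ID = "https://app.example.com/oauth/client-metadata.json"
REDIRECT_URI = "http://localhost:3000/callback"


def authorization_url(endpoint: str, state: str, code_verifier: str) -> str:
    """Hypothetical helper; assumes the endpoint has no existing query string."""
    digest = hashlib.sha256(code_verifier.encode("ascii")).digest()
    # PKCE S256 challenge: base64url of the SHA-256 digest, without padding.
    challenge = base64.urlsafe_b64encode(digest).rstrip(b"=").decode("ascii")
    query = urlencode({
        "response_type": "code",
        "client_id": CLIENT_ID,
        "redirect_uri": REDIRECT_URI,
        "state": state,
        "code_challenge": challenge,
        "code_challenge_method": "S256",
    })
    return f"{endpoint}?{query}"


def token_request_body(code: str, code_verifier: str) -> str:
    """Hypothetical helper: form-encoded body for the code exchange (no secret)."""
    return urlencode({
        "grant_type": "authorization_code",
        "code": code,
        "client_id": CLIENT_ID,
        "redirect_uri": REDIRECT_URI,
        "code_verifier": code_verifier,
    })
```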

### Advertising CIMD Support

Authorization servers advertise support for Client ID Metadata Documents (CIMD) by including the following property in their OAuth Authorization Server Metadata:

```json theme={null}
{
  "client_id_metadata_document_supported": true
}
```

MCP clients **SHOULD** check for this capability and **MAY** fall back to
[Dynamic Client Registration](#dynamic-client-registration)
or [pre-registration](#pre-registration) if it is not advertised.
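
The property sits at the top level of the metadata, next to fields such as `issuer`. This non-normative sketch shows it in context; the `auth.example.com` URLs and the function name are hypothetical.

```python
import json

# Hypothetical, abbreviated authorization server metadata response.
RAW_METADATA = """{
  "issuer": "https://auth.example.com",
  "authorization_endpoint": "https://auth.example.com/authorize",
  "token_endpoint": "https://auth.example.com/token",
  "response_types_supported": ["code"],
  "client_id_metadata_document_supported": true
}"""


def supports_cimd(raw_metadata: str) -> bool:
    """Return True only for a JSON boolean true; absent or other values do not count."""
    metadata = json.loads(raw_metadata)
    return metadata.get("client_id_metadata_document_supported") is True
```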

## Pre-registration

MCP clients **SHOULD** support an option for static client credentials, such as those supplied by a pre-registration flow. For example, a client could:

1. Hardcode a client ID (and, if applicable, client credentials) specifically for the MCP client to use when
   interacting with that authorization server, or
2. Present a UI that lets users enter these details after registering an
   OAuth client themselves (e.g., through a configuration interface hosted by the
   server).
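
A command-line client might combine both options as in this non-normative sketch, where terminal prompts stand in for the UI. The issuer URL, client ID, and all names are hypothetical.

```python
import getpass
from dataclasses import dataclass
from typing import Callable, Optional


@dataclass(frozen=True)
class StaticCredentials:
    client_id: str
    client_secret: Optional[str] = None  # None for clients without a secret


# Option 1: hardcoded per authorization server (hypothetical values).
BUILT_IN = {"https://auth.example.com": StaticCredentials("example-client-id")}


def static_credentials(
    issuer: str,
    ask: Callable[[str], str] = input,
    ask_secret: Callable[[str], str] = getpass.getpass,
) -> StaticCredentials:
    """Return built-in credentials for the issuer, or prompt the user for them."""
    if issuer in BUILT_IN:
        return BUILT_IN[issuer]
    # Option 2: the user registered a client and enters the details.
    client_id = ask(f"Client ID registered with {issuer}: ").strip()
    secret = ask_secret("Client secret (leave empty if none): ").strip()
    return StaticCredentials(client_id, secret or None)
```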

## Dynamic Client Registration

> [!WARNING]
>
> **Deprecated**: Dynamic Client Registration is deprecated as of protocol
> version `2026-07-28` ([PR
> \#2858](https://github.com/modelcontextprotocol/modelcontextprotocol/pull/2858)).
> Under the [feature lifecycle policy](/community/feature-lifecycle), it remains
> in the specification for at least twelve months after that revision's release
> before it becomes eligible for removal. New implementations should use [Client
> ID Metadata Documents](#client-id-metadata-documents) instead. This option
> remains available for backwards compatibility with authorization servers that
> do not support Client ID Metadata Documents. See the [deprecated features
> registry](/specification/2026-07-28/deprecated).

MCP clients and authorization servers **MAY** support the
OAuth 2.0 Dynamic Client Registration Protocol [RFC7591](https://datatracker.ietf.org/doc/html/rfc7591)
to allow MCP clients to obtain OAuth client IDs without user interaction.
This option is included for backwards compatibility with earlier versions of the MCP authorization spec.
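
In RFC 7591, the client sends its metadata as a JSON `POST` to the `registration_endpoint`, and a successful response contains the issued `client_id`. A non-normative sketch, assuming a native client without a secret and a server that does not require an initial access token (function names are hypothetical):

```python
import json
import urllib.request
from typing import Any, Dict, List


def build_registration_request(endpoint: str, redirect_uris: List[str]) -> urllib.request.Request:
    """Hypothetical helper; assumes a native client that uses no client secret."""
    metadata = {
        "client_name": "Example MCP Client",
        "redirect_uris": redirect_uris,
        "application_type": "native",
        "grant_types": ["authorization_code"],
        "response_types": ["code"],
        "token_endpoint_auth_method": "none",
    }
    return urllib.request.Request(
        endpoint,
        data=json.dumps(metadata).encode("utf-8"),
        headers={"Content-Type": "application/json"},
        method="POST",
    )


def register(endpoint: str, redirect_uris: List[str]) -> Dict[str, Any]:
    """Send the request; urlopen raises HTTPError if the server rejects it."""
    request = build_registration_request(endpoint, redirect_uris)
    with urllib.request.urlopen(request, timeout=10) as response:
        return json.load(response)
```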

### Application Type and Redirect URI Constraints

When authorization servers support OpenID Connect (OIDC) and
Dynamic Client Registration, they may enforce additional
constraints on redirect URIs based on the `application_type`
parameter as defined in
[OpenID Connect Dynamic Client Registration 1.0](https://openid.net/specs/openid-connect-registration-1_0.html).

MCP clients **MUST** specify an appropriate `application_type`
during Dynamic Client Registration. When omitted, it defaults to
`"web"` under OIDC, which can conflict with native-style redirect
URIs; non-OIDC servers safely ignore the parameter.

* **Native applications** (desktop applications, mobile apps,
  CLI tools, and locally hosted web applications accessed via
  `localhost`) **SHOULD** use `application_type: "native"`
* **Web applications** (remote browser-based applications
  served from a non-local host) **SHOULD** use
  `application_type: "web"`
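
A library that is not told what kind of application it runs in could guess a default from the redirect URIs. The heuristic below is an assumption for illustration, not part of this specification, and the function name is hypothetical.

```python
from typing import Sequence
from urllib.parse import urlsplit

LOOPBACK_HOSTS = {"localhost", "127.0.0.1", "::1"}


def infer_application_type(redirect_uris: Sequence[str]) -> str:
    """Hypothetical heuristic: "native" only if every redirect URI looks local."""
    if not redirect_uris:
        raise ValueError("at least one redirect URI is required")

    def looks_native(uri: str) -> bool:
        parts = urlsplit(uri)
        # Custom schemes (e.g. com.example.app:/callback) suggest an installed app.
        if parts.scheme not in ("http", "https"):
            return True
        return parts.hostname in LOOPBACK_HOSTS

    return "native" if all(map(looks_native, redirect_uris)) else "web"
```

The guess is wrong for a mobile app that receives redirects on a remote HTTPS URL, so an explicit setting is preferable whenever the application type is known.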

MCP clients **MUST** be prepared to handle registration
failures due to redirect URI constraints when authorization
servers implement OIDC. When a registration request is rejected,
clients **SHOULD** surface a meaningful error to the user or
developer. Clients **MAY** retry registration with an adjusted
`application_type` or with redirect URIs that conform to the
authorization server's requirements for the given application
type.
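
The retry and error reporting could be sketched as follows (non-normative). RFC 7591 uses `201 Created` for success and defines the `invalid_redirect_uri` and `invalid_client_metadata` error codes; retrying only on those two is an assumption. The `post` callable, which sends one registration request and returns the status and parsed body, is hypothetical.

```python
from typing import Any, Callable, Dict, Sequence, Tuple

Json = Dict[str, Any]

# Assumption: only these errors are worth retrying with adjusted metadata.
RETRYABLE_ERRORS = {"invalid_redirect_uri", "invalid_client_metadata"}


class RegistrationError(Exception):
    """Hypothetical error carrying a message for the user or developer."""


def register_with_fallback(
    post: Callable[[Json], Tuple[int, Json]],  # hypothetical transport
    candidates: Sequence[Json],
) -> Json:
    """Try each candidate metadata object in order until one is accepted."""
    message = "no registration metadata to try"
    for metadata in candidates:
        status, body = post(metadata)
        if status == 201:
            return body
        error = body.get("error", f"HTTP {status}")
        message = f"{error}: {body.get('error_description', 'no description')}"
        if error not in RETRYABLE_ERRORS:
            break  # adjusting the metadata is unlikely to help
    raise RegistrationError(f"client registration failed ({message})")
```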

## Authorization Server Binding

Clients that use pre-registered credentials, or persist client credentials obtained via Dynamic Client
Registration, **MUST** associate those
credentials with the specific authorization server that issued them,
keyed by the authorization server's `issuer` identifier. When the
authorization server changes (detected via updated
[protected resource metadata](/specification/2026-07-28/basic/authorization/authorization-server-discovery#authorization-server-location)),
clients **MUST NOT** reuse client credentials
from a different authorization server and **MUST** re-register
with the new authorization server.
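
For dynamically registered clients, keying the store by `issuer` means a lookup for a new authorization server never returns another server's credentials. This non-normative sketch keeps the store in memory instead of persisting it; the class name and the `register` callback are hypothetical.

```python
from typing import Any, Callable, Dict

Credentials = Dict[str, Any]


class CredentialStore:
    """Hypothetical in-memory store; a real client would persist entries securely."""

    def __init__(self) -> None:
        self._by_issuer: Dict[str, Credentials] = {}

    def get_or_register(
        self, issuer: str, register: Callable[[str], Credentials]
    ) -> Credentials:
        # An unknown issuer triggers a fresh registration with that server.
        if issuer not in self._by_issuer:
            self._by_issuer[issuer] = register(issuer)
        return self._by_issuer[issuer]
```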

Pre-registered credentials are inherently specific to a particular
authorization server. If the authorization server indicated by
protected resource metadata no longer matches the one the
credentials were registered with, clients **SHOULD** surface an
error rather than silently attempting to use mismatched credentials.

Client IDs based on Client ID Metadata Documents are portable
across authorization servers, since they are self-hosted HTTPS URLs
resolved by the authorization server on demand. No re-registration
is needed when the authorization server changes.
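
The three mechanisms therefore react differently to a change of authorization server. A non-normative sketch of that decision, in which the enum, the exception, and the `register` callback are hypothetical:

```python
from enum import Enum, auto
from typing import Callable


class Mechanism(Enum):
    METADATA_DOCUMENT = auto()
    PRE_REGISTERED = auto()
    DYNAMIC = auto()


class IssuerMismatch(Exception):
    """Hypothetical error to surface to the user."""


def resolve_client_id(
    mechanism: Mechanism,
    client_id: str,
    bound_issuer: str,
    current_issuer: str,
    register: Callable[[str], str],  # hypothetical: returns a newly issued client ID
) -> str:
    """Return a client ID that is valid for the current authorization server."""
    # Metadata document URLs are portable, and an unchanged issuer needs no action.
    if mechanism is Mechanism.METADATA_DOCUMENT or bound_issuer == current_issuer:
        return client_id
    if mechanism is Mechanism.DYNAMIC:
        return register(current_issuer)
    # Pre-registered credentials belong to one server, so report the mismatch.
    raise IssuerMismatch(
        f"credentials were registered with {bound_issuer}, not {current_issuer}"
    )
```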