# Authorization
Source: https://modelcontextprotocol.io/specification/2026-07-28/basic/authorization/index

## Introduction

### Purpose and Scope

The Model Context Protocol provides authorization capabilities at the transport level,
enabling MCP clients to make requests to restricted MCP servers on behalf of resource
owners. This specification defines the authorization flow for HTTP-based transports.

### Protocol Requirements

Authorization is **OPTIONAL** for MCP implementations. When supported:

* Implementations using an HTTP-based transport **SHOULD** conform to this specification.
* Implementations using an STDIO transport **SHOULD NOT** follow this specification, and
  instead retrieve credentials from the environment.
* Implementations using alternative transports **MUST** follow established security best
  practices for their protocol.

### Standards Compliance

This authorization mechanism is based on the established specifications listed below, but
implements a selected subset of their features to ensure security and interoperability
while maintaining simplicity:

* OAuth 2.1 IETF DRAFT ([draft-ietf-oauth-v2-1-13](https://datatracker.ietf.org/doc/html/draft-ietf-oauth-v2-1-13))
* OAuth 2.0 Bearer Token Usage
  ([RFC6750](https://datatracker.ietf.org/doc/html/rfc6750))
* OAuth 2.0 Authorization Server Metadata
  ([RFC8414](https://datatracker.ietf.org/doc/html/rfc8414))
* OAuth 2.0 Dynamic Client Registration Protocol
  ([RFC7591](https://datatracker.ietf.org/doc/html/rfc7591))
* Resource Indicators for OAuth 2.0
  ([RFC8707](https://www.rfc-editor.org/rfc/rfc8707.html))
* OAuth 2.0 Protected Resource Metadata ([RFC9728](https://datatracker.ietf.org/doc/html/rfc9728))
* OAuth 2.0 Authorization Server Issuer Identification ([RFC9207](https://datatracker.ietf.org/doc/html/rfc9207))
* OAuth Client ID Metadata Documents ([draft-ietf-oauth-client-id-metadata-document-00](https://datatracker.ietf.org/doc/html/draft-ietf-oauth-client-id-metadata-document-00))
* [OpenID Connect Discovery 1.0](https://openid.net/specs/openid-connect-discovery-1_0.html)
* OpenID Connect Dynamic Client Registration 1.0 ([OpenID Connect Registration](https://openid.net/specs/openid-connect-registration-1_0.html))

## Roles

A protected *MCP server* acts as an [OAuth 2.1 resource server](https://www.ietf.org/archive/id/draft-ietf-oauth-v2-1-13.html#name-roles),
capable of accepting and responding to protected resource requests using access tokens.

An *MCP client* acts as an [OAuth 2.1 client](https://www.ietf.org/archive/id/draft-ietf-oauth-v2-1-13.html#name-roles),
making protected resource requests on behalf of a resource owner.

The *authorization server* is responsible for interacting with the user (if necessary) and issuing access tokens for use at the MCP server.
The implementation details of the authorization server are beyond the scope of this specification. It may be co-hosted with the
resource server or run as a separate entity. [Authorization Server Discovery](/specification/2026-07-28/basic/authorization/authorization-server-discovery)
specifies how an MCP server indicates the location of its corresponding authorization server to a client.

## Overview

1. Authorization servers **MUST** implement OAuth 2.1 with appropriate security
   measures for both confidential and public clients.

2. Authorization servers and MCP clients **SHOULD** support [OAuth Client ID Metadata Documents](/specification/2026-07-28/basic/authorization/client-registration#client-id-metadata-documents)
   ([draft-ietf-oauth-client-id-metadata-document-00](https://datatracker.ietf.org/doc/html/draft-ietf-oauth-client-id-metadata-document-00)).

3. Authorization servers and MCP clients **MAY** support the OAuth 2.0 Dynamic Client Registration
   Protocol ([RFC7591](https://datatracker.ietf.org/doc/html/rfc7591)). Note that
   [Dynamic Client Registration](/specification/2026-07-28/basic/authorization/client-registration#dynamic-client-registration)
   is deprecated and retained for backwards compatibility with authorization servers that do not support Client ID Metadata Documents.

4. MCP servers **MUST** implement OAuth 2.0 Protected Resource Metadata ([RFC9728](https://datatracker.ietf.org/doc/html/rfc9728)).
   MCP clients **MUST** use OAuth 2.0 Protected Resource Metadata for [authorization server discovery](/specification/2026-07-28/basic/authorization/authorization-server-discovery).

5. MCP authorization servers **MUST** provide at least one of the following discovery mechanisms:

   * OAuth 2.0 Authorization Server Metadata ([RFC8414](https://datatracker.ietf.org/doc/html/rfc8414))
   * [OpenID Connect Discovery 1.0](https://openid.net/specs/openid-connect-discovery-1_0.html)

   MCP clients **MUST** support both [discovery mechanisms](/specification/2026-07-28/basic/authorization/authorization-server-discovery#authorization-server-metadata-discovery) to obtain the information required to interact with the authorization server.

## Authorization Server Discovery

MCP servers advertise their associated authorization servers through OAuth 2.0 Protected
Resource Metadata, and MCP clients determine authorization server endpoints and supported
capabilities through authorization server metadata discovery. Implementations **MUST**
follow the normative discovery requirements defined in
[Authorization Server Discovery](/specification/2026-07-28/basic/authorization/authorization-server-discovery).
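
As a rough illustration of how the two discovery steps chain together, the sketch below reads
the `authorization_servers` field (RFC 9728) from a Protected Resource Metadata document and
derives candidate metadata URLs. The helper names and the choice of the first listed server are
made for illustration; the order of the candidates follows the linked page, which is normative.

```python
from urllib.parse import urlsplit


def metadata_urls(issuer: str) -> list[str]:
    """Hypothetical helper: candidate metadata URLs for an issuer."""
    parts = urlsplit(issuer)
    origin = f"{parts.scheme}://{parts.netloc}"
    path = parts.path.rstrip("/")
    # Clients MUST try the endpoints in this priority order.
    candidates = [
        # RFC 8414: well-known segment inserted between host and path.
        f"{origin}/.well-known/oauth-authorization-server{path}",
        # OpenID configuration using the same insertion style.
        f"{origin}/.well-known/openid-configuration{path}",
        # OpenID Connect Discovery 1.0: well-known segment appended.
        f"{origin}{path}/.well-known/openid-configuration",
    ]
    # Without a path the last two coincide, so drop duplicates in order.
    return list(dict.fromkeys(candidates))


def discovery_candidates(resource_metadata: dict) -> list[str]:
    """Hypothetical helper: pick an authorization server and list its URLs."""
    servers = resource_metadata.get("authorization_servers") or []
    if not servers:
        raise ValueError("no authorization server advertised")
    # Assumption: take the first entry; real clients may apply other policy.
    return metadata_urls(servers[0])
```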

## Client Registration

Before initiating the authorization flow, MCP clients **MUST** obtain a client ID through
one of three registration mechanisms: Client ID Metadata Documents, pre-registration, or
Dynamic Client Registration, following the requirements and selection priority defined in
[Client Registration](/specification/2026-07-28/basic/authorization/client-registration).
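
A minimal sketch of choosing among the three mechanisms might look as follows. The priority
order and the `client_id_metadata_document_supported` metadata flag follow the linked page,
which defines the selection priority; the function name is hypothetical, and
`registration_endpoint` comes from RFC 8414.

```python
from typing import Optional


def choose_registration(
    as_metadata: dict,
    preregistered_id: Optional[str] = None,
    metadata_document_url: Optional[str] = None,
) -> tuple[str, str]:
    """Hypothetical helper returning (mechanism, client ID or endpoint)."""
    # Clients supporting all options SHOULD use this priority order.
    if preregistered_id:
        return "pre-registered", preregistered_id
    # The authorization server signals support through this metadata flag.
    supports_documents = as_metadata.get("client_id_metadata_document_supported")
    if metadata_document_url and supports_documents:
        # The HTTPS URL of the document itself serves as the client_id.
        return "client-id-metadata-document", metadata_document_url
    endpoint = as_metadata.get("registration_endpoint")
    if endpoint:
        # Deprecated fallback: the client_id comes from registering here.
        return "dynamic", endpoint
    # Last option: the caller prompts the user to enter the client information.
    raise LookupError("no usable registration mechanism")
```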

## Scope Selection Strategy

MCP servers **SHOULD** include a `scope` parameter in the `WWW-Authenticate` header as defined in
[RFC 6750 Section 3](https://datatracker.ietf.org/doc/html/rfc6750#section-3)
to indicate the scopes required for accessing the resource. This tells clients immediately
which scopes to request during authorization, which supports the principle of least privilege
and keeps clients from requesting excessive permissions.

The scopes included in the `WWW-Authenticate` challenge **MAY** match `scopes_supported`, be a subset
or superset of it, or be an alternative collection that is neither a strict subset nor a
superset. Clients **MUST NOT** assume any particular set relationship between the challenged
scope set and `scopes_supported`. Clients **MUST** treat the scopes provided in the
challenge as authoritative for the current operation. These scopes are required to
satisfy the current request. When re-authorizing, clients **SHOULD** include these scopes
alongside any previously granted scopes to avoid losing permissions needed for other operations
(see [Step-Up Authorization Flow](#step-up-authorization-flow)). Servers **SHOULD** strive for
consistency in how they construct scope sets, but they are not required to surface every dynamically
issued scope through `scopes_supported`.

Example 401 response with scope guidance:

```http theme={null}
HTTP/1.1 401 Unauthorized
WWW-Authenticate: Bearer resource_metadata="https://mcp.example.com/.well-known/oauth-protected-resource",
                         scope="files:read"
```
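
A client needs both `resource_metadata` and `scope` from such a header. The following is a
simplified sketch, assuming a single `Bearer` challenge whose parameter values are all quoted
strings; `parse_bearer_challenge` is a hypothetical name, and a production parser would also
handle multiple challenges and unquoted values.

```python
import re

# Matches name="value", allowing backslash escapes inside the quotes.
_PARAM = re.compile(r'([A-Za-z_][\w-]*)\s*=\s*"((?:[^"\\]|\\.)*)"')


def parse_bearer_challenge(header: str) -> dict[str, str]:
    """Hypothetical helper; assumes one challenge with quoted values."""
    scheme, _, rest = header.strip().partition(" ")
    if scheme.lower() != "bearer":
        raise ValueError("not a Bearer challenge")
    return {
        name.lower(): re.sub(r"\\(.)", r"\1", value)  # remove escapes
        for name, value in _PARAM.findall(rest)
    }


challenge = parse_bearer_challenge(
    'Bearer resource_metadata="https://mcp.example.com/.well-known/oauth-protected-resource", '
    'scope="files:read"'
)
# The scope value is a space-delimited list.
required_scopes = challenge.get("scope", "").split()
```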

When implementing authorization flows, MCP clients **SHOULD** follow the principle of least privilege by requesting
only the scopes necessary for their intended operations. During the initial authorization handshake, MCP clients
**SHOULD** follow this priority order for scope selection:

1. **Use the `scope` parameter** from the initial `WWW-Authenticate` header in the 401 response, if provided.
2. **If `scope` is not available**, use all scopes defined in `scopes_supported` from the Protected Resource Metadata document, omitting the `scope` parameter if `scopes_supported` is undefined.
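
This priority order can be sketched as a small function. The name `select_initial_scope` is
hypothetical, and treating an empty `scopes_supported` list like an undefined one is an
assumption not stated above.

```python
from typing import Optional


def select_initial_scope(
    challenge_scope: Optional[str], resource_metadata: dict
) -> Optional[str]:
    """Hypothetical helper; None means omit the scope parameter."""
    # Priority 1: the scope from the 401 WWW-Authenticate challenge.
    if challenge_scope:
        return challenge_scope
    # Priority 2: every scope listed in scopes_supported.
    supported = resource_metadata.get("scopes_supported")
    # Assumption: an empty list is handled like an undefined field.
    return " ".join(supported) if supported else None
```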

The `scopes_supported` field is intended to represent the minimal set of scopes necessary
for basic functionality (see [Scope Minimization](/docs/2026-07-28/tutorials/security/security_best_practices#scope-minimization)),
with additional scopes requested incrementally through the step-up authorization flow steps
described in the [Scope Challenge Handling](#scope-challenge-handling) section.

## Authorization Flow Steps

The registration step shown in the flow uses one of the mechanisms defined in
[Client Registration](/specification/2026-07-28/basic/authorization/client-registration).

The complete authorization flow proceeds as follows:

```mermaid theme={null}
sequenceDiagram
    participant B as User-Agent (Browser)
    participant C as Client
    participant M as MCP Server (Resource Server)
    participant A as Authorization Server

    C->>M: MCP request without token
    M->>C: HTTP 401 Unauthorized with WWW-Authenticate header
    Note over C: Extract resource_metadata URL from WWW-Authenticate

    C->>M: Request Protected Resource Metadata
    M->>C: Return metadata

    Note over C: Parse metadata and extract authorization server(s)<br/>Client determines AS to use

    C->>A: GET Authorization server metadata endpoint
    Note over C,A: Try OAuth 2.0 and OpenID Connect<br/>discovery endpoints in priority order
    A-->>C: Authorization server metadata

    alt Client ID Metadata Documents
        Note over C: Client uses HTTPS URL as client_id
        Note over A: Server detects URL-formatted client_id
        A->>C: Fetch metadata from client_id URL
        C-->>A: JSON metadata document
        Note over A: Validate metadata and redirect_uris
    else Dynamic client registration
        C->>A: POST /register
        A->>C: Client Credentials
    else Pre-registered client
        Note over C: Use existing client_id
    end

    Note over C: Generate PKCE parameters<br/>Include resource parameter<br/>Apply scope selection strategy<br/>Record expected issuer
    C->>B: Open browser with authorization URL + code_challenge + resource
    B->>A: Authorization request with resource parameter
    Note over A: User authorizes
    A->>B: Redirect to callback with authorization code + iss
    B->>C: Authorization code callback
    Note over C: Validate iss against recorded issuer (RFC 9207)
    C->>A: Token request + code_verifier + resource
    A->>C: Access token (+ refresh token)
    C->>M: MCP request with access token
    M-->>C: MCP response
    Note over C,M: MCP communication continues with valid token
```
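
The "Generate PKCE parameters" step in the diagram yields the `code_challenge` sent with the
authorization request and the `code_verifier` sent with the token request. A minimal sketch,
assuming the `S256` method from RFC 7636 and using hypothetical helper names:

```python
import base64
import hashlib
import secrets


def s256_challenge(verifier: str) -> str:
    """BASE64URL(SHA256(verifier)) without padding (assumes S256)."""
    digest = hashlib.sha256(verifier.encode("ascii")).digest()
    return base64.urlsafe_b64encode(digest).rstrip(b"=").decode("ascii")


def new_pkce_pair() -> tuple[str, str]:
    """Hypothetical helper returning (code_verifier, code_challenge)."""
    # 32 random bytes encode to 43 URL-safe characters, the RFC 7636 minimum.
    verifier = secrets.token_urlsafe(32)
    return verifier, s256_challenge(verifier)
```

Only the challenge travels through the browser, so a party that intercepts the authorization
code still lacks the verifier needed to redeem it.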

### Authorization Response Validation

Before redirecting the user-agent, the client **MUST** record the `issuer` value from the selected authorization server's validated metadata document (see [Authorization Server Metadata Discovery](/specification/2026-07-28/basic/authorization/authorization-server-discovery#authorization-server-metadata-discovery)) and associate it with the same per-request record used to store the PKCE code verifier (and the `state` value, if used). The validation in this section depends on that recorded value being authentic; it provides no protection if the expected issuer was obtained from an unvalidated source.
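
One possible shape for that per-request record is sketched below. Keying the record by `state`, storing it in memory, and the names `PendingAuthorization`, `begin_authorization`, and `take_pending` are all assumptions for illustration.

```python
import secrets
from dataclasses import dataclass


@dataclass(frozen=True)
class PendingAuthorization:
    """Hypothetical per-request record."""
    issuer: str
    code_verifier: str


# Assumption: an in-memory store keyed by the state value.
_pending: dict[str, PendingAuthorization] = {}


def begin_authorization(validated_metadata: dict, code_verifier: str) -> str:
    """Record issuer and verifier before redirecting; return the state."""
    state = secrets.token_urlsafe(16)
    # The caller must pass metadata that has already been validated.
    _pending[state] = PendingAuthorization(validated_metadata["issuer"], code_verifier)
    return state


def take_pending(state: str) -> PendingAuthorization:
    """Remove and return the record so that each state is usable once."""
    record = _pending.pop(state, None)
    if record is None:
        raise LookupError("unknown or already used state")
    return record
```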

MCP authorization servers **SHOULD** include the `iss` parameter in authorization responses, including error responses, as defined in [RFC9207 Section 2](https://datatracker.ietf.org/doc/html/rfc9207#section-2). Authorization servers that include the `iss` parameter **MUST** advertise this by setting `authorization_response_iss_parameter_supported` to `true` in their metadata ([RFC9207 Section 2.3](https://datatracker.ietf.org/doc/html/rfc9207#section-2.3)).

On receiving the authorization response, MCP clients **MUST** apply the validation in [RFC9207 Section 2.4](https://datatracker.ietf.org/doc/html/rfc9207#section-2.4) before transmitting the authorization code to any token endpoint:

| `authorization_response_iss_parameter_supported` | `iss` in response | Client action |
| - | - | - |
| `true` | present | Compare to the recorded issuer using simple string comparison ([RFC3986 Section 6.2.1][1]) |
| `true` | absent | Reject the response |
| `false` or absent | present | Compare to the recorded issuer using simple string comparison ([RFC3986 Section 6.2.1][1]) |
| `false` or absent | absent | Proceed |

[1]: https://datatracker.ietf.org/doc/html/rfc3986#section-6.2.1

The third row applies the local-policy provision in [RFC9207 Section 2.4](https://datatracker.ietf.org/doc/html/rfc9207#section-2.4): this specification compares a present `iss` against the recorded issuer regardless of metadata advertisement, to accommodate authorization servers that emit `iss` before updating their metadata.

A future revision of this specification is expected to upgrade authorization server inclusion of `iss` from **SHOULD** to **MUST**. Implementers are encouraged to emit and validate `iss` now to ease that transition; client rejection behavior on `iss` absence will continue to be keyed on `authorization_response_iss_parameter_supported` until that revision defines the upgrade path.

After decoding the `iss` value from the `application/x-www-form-urlencoded` response per [RFC 9207 Section 2.4](https://datatracker.ietf.org/doc/html/rfc9207#section-2.4), clients **MUST NOT** apply scheme or host case folding, default-port elision, trailing-slash normalization, or percent-encoding normalization ([RFC 3986 Sections 6.2.2-6.2.3](https://datatracker.ietf.org/doc/html/rfc3986#section-6.2.2)) before comparison.

This validation applies equally to error responses: on mismatch, the client **MUST NOT** act on or display `error`, `error_description`, or `error_uri`.
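
The decision table and the rule against normalization can be sketched together. This example assumes the response arrives in the query string of the callback URL and rejects a repeated `iss`; the names `validate_authorization_response` and `IssuerValidationError` are hypothetical.

```python
from urllib.parse import parse_qs, urlsplit


class IssuerValidationError(Exception):
    """Hypothetical error: the response must be discarded unread."""


def validate_authorization_response(
    callback_url: str, recorded_issuer: str, as_metadata: dict
) -> dict[str, str]:
    # Assumption: query-string response; parse_qs performs form decoding.
    params = parse_qs(urlsplit(callback_url).query, keep_blank_values=True)
    iss_values = params.get("iss", [])
    if len(iss_values) > 1:
        # Assumption: treat a repeated iss as invalid.
        raise IssuerValidationError("repeated iss parameter")
    if iss_values:
        # Rows 1 and 3: exact string comparison, no normalization.
        if iss_values[0] != recorded_issuer:
            raise IssuerValidationError("issuer mismatch")
    elif as_metadata.get("authorization_response_iss_parameter_supported") is True:
        # Row 2: support was advertised but iss is missing.
        raise IssuerValidationError("missing iss parameter")
    # Row 4, or a matching iss: code or error fields may now be used.
    return {name: values[0] for name, values in params.items()}
```

Because the function returns the parameters only after the check, neither `code` nor the error fields can be read from a response that fails validation.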

## Resource Parameter Implementation

MCP clients **MUST** implement Resource Indicators for OAuth 2.0 as defined in [RFC 8707](https://www.rfc-editor.org/rfc/rfc8707.html)
to explicitly specify the target resource for which the token is being requested. The `resource` parameter:

1. **MUST** be included in both authorization requests and token requests.
2. **MUST** identify the MCP server that the client intends to use the token with.
3. **MUST** use the canonical URI of the MCP server as defined in [RFC 8707 Section 2](https://www.rfc-editor.org/rfc/rfc8707.html#name-access-token-request).

### Canonical Server URI

For the purposes of this specification, the canonical URI of an MCP server is the resource identifier specified in
[RFC 8707 Section 2](https://www.rfc-editor.org/rfc/rfc8707.html#section-2) and aligns with the `resource` parameter in
[RFC 9728](https://datatracker.ietf.org/doc/html/rfc9728).

MCP clients **SHOULD** provide the most specific URI that they can for the MCP server they intend to access, following the guidance in [RFC 8707](https://www.rfc-editor.org/rfc/rfc8707). While the canonical form uses lowercase scheme and host components, implementations **SHOULD** accept uppercase scheme and host components for robustness and interoperability.

Examples of valid canonical URIs:

* `https://mcp.example.com/mcp`
* `https://mcp.example.com`
* `https://mcp.example.com:8443`
* `https://mcp.example.com/server/mcp` (when a path component is necessary to identify an individual MCP server)

Examples of invalid canonical URIs:

* `mcp.example.com` (missing scheme)
* `https://mcp.example.com#fragment` (contains fragment)

> **Note:** While both `https://mcp.example.com/` (with trailing slash) and `https://mcp.example.com` (without trailing slash) are technically valid absolute URIs according to [RFC 3986](https://www.rfc-editor.org/rfc/rfc3986), implementations **SHOULD** consistently use the form without the trailing slash for better interoperability unless the trailing slash is semantically significant for the specific resource.
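
These rules can be approximated by a small normalizer. The function name and the `keep_trailing_slash` flag are hypothetical, and the sketch assumes the URI carries no userinfo component.

```python
from urllib.parse import urlsplit, urlunsplit


def canonical_resource(uri: str, keep_trailing_slash: bool = False) -> str:
    """Hypothetical helper producing a canonical MCP server URI."""
    if "#" in uri:
        raise ValueError("canonical URI must not contain a fragment")
    parts = urlsplit(uri)
    if not parts.scheme or not parts.netloc:
        raise ValueError("canonical URI needs a scheme and a host")
    # Drop the trailing slash unless it is significant for this resource.
    path = parts.path if keep_trailing_slash else parts.path.rstrip("/")
    # Assumption: no userinfo, so lowercasing netloc affects only the host.
    return urlunsplit(
        (parts.scheme.lower(), parts.netloc.lower(), path, parts.query, "")
    )
```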

For example, if accessing an MCP server at `https://mcp.example.com`, the authorization request would include:

```
&resource=https%3A%2F%2Fmcp.example.com
```

MCP clients **MUST** send this parameter regardless of whether authorization servers support it.
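
To show the parameter in both places where it is required, the sketch below builds an authorization URL and a token request body. It assumes a public client using the authorization code grant with PKCE `S256` and an endpoint URL without an existing query string; the function names are hypothetical.

```python
from urllib.parse import urlencode


def authorization_url(endpoint: str, client_id: str, redirect_uri: str,
                      code_challenge: str, state: str, resource: str) -> str:
    """Hypothetical helper; assumes endpoint has no query string."""
    query = urlencode({
        "response_type": "code",
        "client_id": client_id,
        "redirect_uri": redirect_uri,
        "code_challenge": code_challenge,
        "code_challenge_method": "S256",
        "state": state,
        "resource": resource,  # sent unconditionally
    })
    return f"{endpoint}?{query}"


def token_request_body(code: str, code_verifier: str, client_id: str,
                       redirect_uri: str, resource: str) -> str:
    """Hypothetical helper; form-encoded body for a public client."""
    return urlencode({
        "grant_type": "authorization_code",
        "code": code,
        "code_verifier": code_verifier,
        "client_id": client_id,
        "redirect_uri": redirect_uri,
        "resource": resource,  # same value as in the authorization request
    })
```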

## Access Token Usage

### Token Requirements

Access token handling when making requests to MCP servers **MUST** conform to the requirements defined in
[OAuth 2.1 Section 5 "Resource Requests"](https://datatracker.ietf.org/doc/html/draft-ietf-oauth-v2-1-13#section-5).
Specifically:

1. MCP clients **MUST** use the `Authorization` request header field defined in
   [OAuth 2.1 Section 5.1.1](https://datatracker.ietf.org/doc/html/draft-ietf-oauth-v2-1-13#section-5.1.1):

   ```
   Authorization: Bearer <access-token>
   ```

   Authorization **MUST** be included in every HTTP request from client to server.

2. Access tokens **MUST NOT** be included in the URI query string.

Example request:

```http theme={null}
POST /mcp HTTP/1.1
Host: mcp.example.com
Authorization: Bearer eyJhbGciOiJIUzI1NiIs...
Content-Type: application/json
Accept: application/json, text/event-stream
MCP-Protocol-Version: 2026-07-28
Mcp-Method: tools/list

{
  "jsonrpc": "2.0",
  "id": 1,
  "method": "tools/list",
  "params": {
    "_meta": {
      "io.modelcontextprotocol/protocolVersion": "2026-07-28",
      "io.modelcontextprotocol/clientInfo": {
        "name": "ExampleClient",
        "version": "1.0.0"
      },
      "io.modelcontextprotocol/clientCapabilities": {}
    }
  }
}
```
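
One way to satisfy both requirements is to route every outgoing message through a single
builder that places the token in the header and never in the URL. The sketch below mirrors the
headers of the example request using the standard library, and adds the `Mcp-Name` header for
the requests that require it; `build_mcp_request` is a hypothetical name.

```python
import json
from urllib.request import Request


def build_mcp_request(url: str, access_token: str, message: dict) -> Request:
    """Hypothetical helper: builds (but does not send) one MCP request."""
    headers = {
        "Authorization": f"Bearer {access_token}",
        "Content-Type": "application/json",
        "Accept": "application/json, text/event-stream",
        "MCP-Protocol-Version": "2026-07-28",
        # Required for all requests, taken from the method field.
        "Mcp-Method": message["method"],
    }
    if message["method"] in ("tools/call", "resources/read", "prompts/get"):
        params = message["params"]
        # Values that are not safe plain ASCII MUST use the Base64 sentinel
        # format instead (not shown here).
        headers["Mcp-Name"] = params.get("name") or params["uri"]
    return Request(
        url,  # the token is never added to the URL
        data=json.dumps(message).encode("utf-8"),
        headers=headers,
        method="POST",
    )
```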

### Token Handling

MCP servers, acting in their role as an OAuth 2.1 resource server, **MUST** validate access tokens as described in
[OAuth 2.1 Section 5.2](https://datatracker.ietf.org/doc/html/draft-ietf-oauth-v2-1-13#section-5.2).
MCP servers **MUST** validate that access tokens were issued specifically for them as the intended audience,
according to [RFC 8707 Section 2](https://www.rfc-editor.org/rfc/rfc8707.html#section-2).
If validation fails, servers **MUST** respond according to
[OAuth 2.1 Section 5.3](https://datatracker.ietf.org/doc/html/draft-ietf-oauth-v2-1-13#section-5.3)
error handling requirements. Invalid or expired tokens **MUST** receive an HTTP 401
response.

MCP clients **MUST NOT** send the MCP server any tokens other than those issued by the MCP server's authorization server.

MCP servers **MUST** only accept tokens that are valid for use with their
own resources.

MCP servers **MUST NOT** accept or pass along any other tokens.
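
The audience and expiry checks might be sketched as follows. The example assumes JWT-style
claims (`iss`, `aud`, `exp`) whose signature has already been verified elsewhere; the token
format is not mandated here, and `check_claims` and `InvalidToken` are hypothetical names.

```python
import time
from typing import Optional


class InvalidToken(Exception):
    """Hypothetical error that the server maps to an HTTP 401 response."""
    status = 401


def check_claims(claims: dict, issuer: str, resource: str,
                 now: Optional[float] = None) -> None:
    # Assumption: the signature over these claims was verified beforehand.
    now = time.time() if now is None else now
    if claims.get("iss") != issuer:
        raise InvalidToken("token from an unexpected issuer")
    # In a JWT, aud may be a single string or a list of strings.
    aud = claims.get("aud", [])
    audiences = [aud] if isinstance(aud, str) else aud
    if resource not in audiences:
        raise InvalidToken("token was not issued for this server")
    # A missing exp defaults to 0 and is therefore treated as expired.
    if claims.get("exp", 0) <= now:
        raise InvalidToken("token expired")
```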

## Refresh Tokens

This section provides guidance for MCP Clients and MCP Servers when handling or issuing
refresh tokens for both OAuth and OpenID Connect.

**MCP Clients** that desire refresh tokens:

* **MUST** keep refresh tokens confidential in transit and storage as specified in [OAuth 2.1 Section 4.3](https://datatracker.ietf.org/doc/html/draft-ietf-oauth-v2-1-13#section-4.3)
* **SHOULD** include `refresh_token` in their `grant_types` client metadata
* **MAY** add `offline_access` to the `scope` parameter of the authorization and token requests when the authorization server metadata lists it in `scopes_supported`
* **MUST NOT** assume refresh tokens will be issued; the authorization server retains discretion

**MCP Servers** (Protected Resources) **SHOULD NOT** include `offline_access` in the
`WWW-Authenticate` `scope` parameter or in Protected Resource Metadata `scopes_supported`, as refresh
tokens are not a resource requirement.
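
On the client side, this guidance could be sketched as two small helpers with hypothetical
names: one adds `offline_access` only when the authorization server advertises it, and the
other reads the token response without assuming a refresh token is present.

```python
from typing import Optional


def with_offline_access(scopes: list[str], as_metadata: dict) -> list[str]:
    """Hypothetical helper; consults authorization server metadata only."""
    advertised = as_metadata.get("scopes_supported", [])
    if "offline_access" in advertised and "offline_access" not in scopes:
        return [*scopes, "offline_access"]
    return list(scopes)


def read_tokens(token_response: dict) -> tuple[str, Optional[str]]:
    """Hypothetical helper returning (access_token, refresh_token or None)."""
    # The refresh token is optional even when offline_access was requested.
    return token_response["access_token"], token_response.get("refresh_token")
```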

## Error Handling

Servers **MUST** return appropriate HTTP status codes for authorization errors:

| Status Code | Description | Usage |
| - | - | - |
| 401 | Unauthorized | Authorization required or token invalid |
| 403 | Forbidden | Invalid scopes or insufficient permissions |
| 400 | Bad Request | Malformed authorization request |
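
One plausible mapping from a request to these status codes is sketched below. The `lookup`
callback (returning a token's scopes, or `None` for an invalid token) and the function name
are hypothetical, and what counts as malformed is simplified.

```python
from typing import Callable, Optional


def authorization_status(
    auth_header: Optional[str],
    required: set[str],
    lookup: Callable[[str], Optional[set[str]]],  # hypothetical validator
) -> int:
    if not auth_header:
        return 401  # authorization required
    scheme, _, token = auth_header.partition(" ")
    if scheme.lower() != "bearer":
        return 401  # no bearer credentials were presented
    if not token or " " in token:
        return 400  # assumption: simplified check for a malformed request
    granted = lookup(token)
    if granted is None:
        return 401  # invalid or expired token
    if not required <= granted:
        return 403  # valid token, insufficient scope
    return 200
```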

### Scope Challenge Handling

This section covers insufficient scope errors at runtime, when a client already has a
token but needs additional permissions. It follows the error
handling patterns defined in [OAuth 2.1 Section 5](https://datatracker.ietf.org/doc/html/draft-ietf-oauth-v2-1-13#section-5)
and uses the metadata fields from [RFC 9728 (OAuth 2.0 Protected Resource Metadata)](https://datatracker.ietf.org/doc/html/rfc9728).

#### Runtime Insufficient Scope Errors

When a client makes a request at runtime using an access token that has insufficient
scope, the server **SHOULD** respond with:

* `HTTP 403 Forbidden` status code (per [RFC 6750 Section 3.1](https://datatracker.ietf.org/doc/html/rfc6750#section-3.1))
* `WWW-Authenticate` header with the `Bearer` scheme and additional parameters:
  * `error="insufficient_scope"` - indicating the specific type of authorization failure
  * `scope="required_scope1 required_scope2"` - specifying the minimum scopes needed for the operation
  * `resource_metadata` - the URI of the Protected Resource Metadata document (for consistency with 401 responses)
  * `error_description` (optional) - human-readable description of the error

**Server Scope Management**: When responding with insufficient scope errors, servers
**SHOULD** include the scopes needed to satisfy the current operation in the `scope`
parameter, consistent with
[RFC 6750 Section 3.1](https://datatracker.ietf.org/doc/html/rfc6750#section-3.1).
The `scope` attribute describes the scopes necessary to access
the requested resource; servers are not required to include
the client's previously granted scopes.

Whatever scope-inclusion strategy they adopt, servers **SHOULD** include all
scopes required for the current operation in a single challenge.
Challenging incrementally (returning one missing scope, then another
on the subsequent retry) forces multiple authorization round-trips
for a single operation and degrades user experience. The required
scopes may be determined dynamically based on the specific request
arguments and context, but once determined, they should be emitted
together.

Servers **SHOULD** be consistent in their scope inclusion strategy to provide predictable behavior for clients.

Servers **SHOULD** consider the user experience impact when determining which scopes to include in the
response, as misconfigured scopes may require frequent user interaction.

Scope accumulation across operations is a client-side responsibility. See the
[Step-Up Authorization Flow](#step-up-authorization-flow) for the scope-union requirement.

Example insufficient scope response:

```http theme={null}
HTTP/1.1 403 Forbidden
WWW-Authenticate: Bearer error="insufficient_scope",
                         scope="files:write",
                         resource_metadata="https://mcp.example.com/.well-known/oauth-protected-resource",
                         error_description="File write permission required for this operation"
```
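
A server could produce such a challenge as sketched below, listing every scope the operation
needs in one response. The operation names, the `REQUIRED_SCOPES` table, and the function name
are hypothetical, and scope hierarchies are ignored for brevity.

```python
from typing import Optional

METADATA_URL = "https://mcp.example.com/.well-known/oauth-protected-resource"

# Hypothetical static mapping; real servers may compute this per request.
REQUIRED_SCOPES = {
    "write_file": {"files:write"},
    "copy_file": {"files:read", "files:write"},
}


def scope_challenge(operation: str, granted: set[str]) -> Optional[str]:
    """Return a WWW-Authenticate value for a 403, or None if allowed."""
    required = REQUIRED_SCOPES[operation]
    if required <= granted:
        return None
    # Emit the full required set at once; sorting keeps it consistent.
    scope = " ".join(sorted(required))
    return (
        f'Bearer error="insufficient_scope", scope="{scope}", '
        f'resource_metadata="{METADATA_URL}"'
    )
```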

#### Step-Up Authorization Flow

Clients can receive scope-related errors during initial authorization or at runtime (`insufficient_scope`).
Clients **SHOULD** respond to these errors either by requesting a new access token with an increased set of scopes via a step-up authorization flow or by handling the errors in another appropriate way.
Clients acting on behalf of a user **SHOULD** attempt the step-up authorization flow. Clients acting on their own behalf (`client_credentials` clients)
**MAY** attempt the step-up authorization flow or abort the request immediately.

The flow is as follows:

1. **Parse error information** from the authorization server response or `WWW-Authenticate` header
2. **Determine required scopes** by computing the union of the
   client's previously requested scope set and the scopes from
   the current challenge. This ensures previously granted
   permissions are preserved when servers emit per-operation
   scope challenges per
   [RFC 6750 Section 3.1](https://datatracker.ietf.org/doc/html/rfc6750#section-3.1).
   Clients **MAY** also consult the
   [Scope Selection Strategy](#scope-selection-strategy) for
   initial scope selection guidance.
3. **Initiate (re-)authorization** with the determined scope set
4. **Retry the original request** with the new authorization no more than a few times. If it still fails, treat this as a permanent authorization failure

Clients **SHOULD** implement retry limits and **SHOULD** track scope upgrade attempts to avoid
repeated failures for the same resource and operation combination.
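
The step-up steps, the retry limit, and the tracking of failed upgrades can be sketched
together. The `send` and `authorize` callbacks, the `Response` shape, the class names, and the
limit of two retries are assumptions for illustration.

```python
from dataclasses import dataclass


@dataclass
class Response:
    """Hypothetical response with challenge fields already parsed."""
    status: int
    error: str = ""
    scope: str = ""


class PermanentAuthorizationError(Exception):
    pass


class StepUpClient:
    def __init__(self, send, authorize, scopes, max_retries=2):
        # Assumed callbacks: send(resource, operation, token) -> Response,
        # authorize(scopes) -> token.
        self.send, self.authorize = send, authorize
        self.max_retries = max_retries
        self.scopes = set(scopes)
        self.token = authorize(frozenset(self.scopes))
        self.failed = set()  # (resource, operation) pairs that gave up

    def call(self, resource, operation):
        key = (resource, operation)
        if key in self.failed:
            raise PermanentAuthorizationError(key)
        for attempt in range(self.max_retries + 1):
            response = self.send(resource, operation, self.token)
            if response.error != "insufficient_scope":
                return response
            if attempt < self.max_retries:
                # Union of earlier scopes and the challenged scopes.
                self.scopes |= set(response.scope.split())
                self.token = self.authorize(frozenset(self.scopes))
        self.failed.add(key)
        raise PermanentAuthorizationError(key)
```

Remembering failed pairs avoids prompting the user again for an operation that has already
exhausted its retries.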

Servers **MUST** account for scope hierarchies, where a broader scope implies narrower ones, when
deciding whether a token is sufficient for an operation.
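
One way to account for hierarchies is to expand the granted scopes transitively before
comparing them with the required set. The `IMPLIES` table and the `files:admin` scope below
are hypothetical; some authorization servers define scope hierarchies of this kind.

```python
# Hypothetical hierarchy: each key implies the scopes it maps to.
IMPLIES = {
    "files:admin": {"files:write"},
    "files:write": {"files:read"},
}


def expand(granted: set[str]) -> set[str]:
    """Return the granted scopes plus everything they transitively imply."""
    effective, stack = set(), list(granted)
    while stack:
        scope = stack.pop()
        if scope not in effective:  # also guards against cycles
            effective.add(scope)
            stack.extend(IMPLIES.get(scope, ()))
    return effective


def is_sufficient(granted: set[str], required: set[str]) -> bool:
    return required <= expand(granted)
```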

## Security Considerations

Implementations of this specification **MUST** follow the normative security
requirements in [Security Considerations](/specification/2026-07-28/basic/authorization/security-considerations),
covering token audience binding and validation, token theft, communication security,
authorization code protection, mix-up and confused deputy attacks, open redirection,
and Client ID Metadata Document security.

## MCP Authorization Extensions

Several extensions to the core protocol define additional authorization mechanisms. These extensions are:

* **Optional** - Implementations can choose to adopt these extensions
* **Additive** - Extensions do not modify or break core protocol functionality; they add new capabilities while preserving core protocol behavior
* **Composable** - Extensions are modular and designed to work together without conflicts, allowing implementations to adopt multiple extensions simultaneously
* **Versioned independently** - Extensions follow the core MCP versioning cycle but may adopt independent versioning as needed

A list of supported extensions can be found in the [MCP Authorization Extensions](https://github.com/modelcontextprotocol/ext-auth) repository.