# Authorization Security Considerations
Source: https://modelcontextprotocol.io/specification/2026-07-28/basic/authorization/security-considerations

This document outlines security requirements that implementers **MUST** consider when
building MCP clients and servers.

Additionally, implementers **MUST** follow OAuth 2.1 security best practices as outlined in
[OAuth 2.1 Section 7 "Security Considerations"](https://datatracker.ietf.org/doc/html/draft-ietf-oauth-v2-1-13#name-security-considerations).

## Token Audience Binding and Validation

[RFC 8707](https://www.rfc-editor.org/rfc/rfc8707.html) Resource Indicators provide a critical security benefit: they bind tokens to their intended
audiences **when the authorization server supports the capability**. To enable current and future adoption:

* MCP clients **MUST** include the `resource` parameter in authorization and token requests as specified in the [Resource Parameter Implementation](/specification/2026-07-28/basic/authorization#resource-parameter-implementation) section
* MCP servers **MUST** validate that tokens presented to them were specifically issued for their use

The [Security Best Practices document](/docs/2026-07-28/tutorials/security/security_best_practices#token-passthrough)
outlines why token audience validation is crucial and why token passthrough is explicitly forbidden.
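
As a non-normative illustration of the client requirement, the following minimal sketch sends the same `resource` value in both the authorization request and the token request. The endpoint, resource URI, client ID, redirect URI, and function names are hypothetical placeholders.

```python
from urllib.parse import urlencode

# Assumption: every value below is a hypothetical placeholder.
AUTHORIZE_ENDPOINT = "https://auth.example.com/authorize"
MCP_RESOURCE = "https://mcp.example.com/mcp"
CLIENT_ID = "example-client"
REDIRECT_URI = "http://localhost:3000/callback"


def authorization_url(state: str, code_challenge: str) -> str:
    """Build the authorization request URL, naming the target MCP server."""
    query = urlencode({
        "response_type": "code",
        "client_id": CLIENT_ID,
        "redirect_uri": REDIRECT_URI,
        "state": state,
        "code_challenge": code_challenge,
        "code_challenge_method": "S256",
        "resource": MCP_RESOURCE,  # RFC 8707 resource indicator
    })
    return f"{AUTHORIZE_ENDPOINT}?{query}"


def token_request_body(code: str, code_verifier: str) -> str:
    """Build the form-encoded token request, repeating the same resource."""
    return urlencode({
        "grant_type": "authorization_code",
        "code": code,
        "client_id": CLIENT_ID,
        "redirect_uri": REDIRECT_URI,
        "code_verifier": code_verifier,
        "resource": MCP_RESOURCE,
    })
```

Reading the value from a single constant keeps the two requests from naming different resources.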

## Token Theft

Attackers who obtain tokens stored by the client, or cached or logged on the server, can access protected resources with
requests that appear legitimate to resource servers.

Clients and servers **MUST** implement secure token storage and follow OAuth best practices,
as outlined in [OAuth 2.1, Section 7.1](https://datatracker.ietf.org/doc/html/draft-ietf-oauth-v2-1-13#section-7.1).

Authorization servers **SHOULD** issue short-lived access tokens to reduce the impact of leaked tokens.
For public clients, authorization servers **MUST** rotate refresh tokens as described in [OAuth 2.1 Section 4.3.1 "Token Endpoint Extension"](https://datatracker.ietf.org/doc/html/draft-ietf-oauth-v2-1-13#section-4.3.1).
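
One way refresh token rotation might look on the authorization server is sketched here: each use retires the presented token and issues a new one, and replay of a retired token revokes the grant. The class, its methods, and the in-memory storage are hypothetical; storing only token digests is an added precaution, not something this section mandates.

```python
import hashlib
import secrets


class RefreshTokenStore:
    """Hypothetical in-memory store (assumption: single process, no expiry)."""

    def __init__(self) -> None:
        self._active: dict[str, str] = {}   # token digest -> grant ID
        self._retired: dict[str, str] = {}  # token digest -> grant ID

    @staticmethod
    def _digest(token: str) -> str:
        # Keep digests so a leaked store does not reveal usable tokens.
        return hashlib.sha256(token.encode()).hexdigest()

    def issue(self, grant_id: str) -> str:
        token = secrets.token_urlsafe(32)
        self._active[self._digest(token)] = grant_id
        return token

    def rotate(self, token: str) -> str:
        """Exchange a refresh token for a new one, retiring the old one."""
        digest = self._digest(token)
        if digest in self._retired:
            # Replay suggests theft: drop every active token for this grant.
            grant_id = self._retired[digest]
            self._active = {d: g for d, g in self._active.items() if g != grant_id}
            raise PermissionError("refresh token reuse detected; grant revoked")
        grant_id = self._active.pop(digest, None)
        if grant_id is None:
            raise PermissionError("unknown or revoked refresh token")
        self._retired[digest] = grant_id
        return self.issue(grant_id)
```

The server cannot tell whether the attacker or the legitimate client replayed the token, so the sketch revokes the grant and forces a new authorization.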

## Communication Security

Implementations **MUST** follow [OAuth 2.1 Section 1.5 "Communication Security"](https://datatracker.ietf.org/doc/html/draft-ietf-oauth-v2-1-13#section-1.5).

Specifically:

1. All authorization server endpoints **MUST** be served over HTTPS.
2. All redirect URIs **MUST** either point to `localhost` or use HTTPS.
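
The two rules above can be sketched as simple URL checks. The function names are hypothetical, and the sketch assumes `localhost` means the literal host name over plain HTTP (loopback IP literals are left out).

```python
from urllib.parse import urlsplit


def is_valid_server_endpoint(url: str) -> bool:
    """Rule 1: authorization server endpoints are served over HTTPS."""
    parts = urlsplit(url)
    return parts.scheme == "https" and bool(parts.hostname)


def is_valid_redirect_uri(url: str) -> bool:
    """Rule 2: redirect URIs use HTTPS or point to localhost."""
    parts = urlsplit(url)
    if parts.scheme == "https":
        return bool(parts.hostname)
    # Assumption: only the literal host name "localhost" may use plain HTTP.
    return parts.scheme == "http" and parts.hostname == "localhost"
```

Comparing the parsed host rather than a string prefix rejects look-alikes such as `http://localhost.evil.example/` and `http://localhost@evil.example/`.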

## Authorization Code Protection

An attacker who obtains the authorization code from an authorization response can try to redeem it for an access token or otherwise misuse it,
as further described in [OAuth 2.1 Section 7.5](https://datatracker.ietf.org/doc/html/draft-ietf-oauth-v2-1-13#section-7.5).

To mitigate this, MCP clients **MUST** implement PKCE according to [OAuth 2.1 Section 7.5.2](https://datatracker.ietf.org/doc/html/draft-ietf-oauth-v2-1-13#section-7.5.2) and **MUST** verify PKCE support before proceeding with authorization.
PKCE helps prevent authorization code interception and injection attacks by requiring the client to create a secret code verifier and send a challenge derived from it, ensuring that only the original requester can exchange an authorization code for tokens.

MCP clients **MUST** use the `S256` code challenge method when technically capable, as required by [OAuth 2.1 Section 4.1.1](https://datatracker.ietf.org/doc/html/draft-ietf-oauth-v2-1-13#section-4.1.1).
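
A minimal sketch of the `S256` method follows: the challenge is the unpadded base64url encoding of the SHA-256 hash of the verifier. The function names are hypothetical, and the 32-byte verifier entropy is an assumption that yields a 43-character verifier.

```python
import base64
import hashlib
import hmac
import secrets


def s256_challenge(verifier: str) -> str:
    """Return BASE64URL(SHA256(verifier)) without padding."""
    digest = hashlib.sha256(verifier.encode("ascii")).digest()
    return base64.urlsafe_b64encode(digest).rstrip(b"=").decode("ascii")


def new_pkce_pair() -> tuple[str, str]:
    """Client side: create a secret verifier and its challenge."""
    # Assumption: 32 random bytes, which encode to 43 URL-safe characters.
    verifier = secrets.token_urlsafe(32)
    return verifier, s256_challenge(verifier)


def verifier_matches(verifier: str, stored_challenge: str) -> bool:
    """Server side: recompute the challenge and compare in constant time."""
    return hmac.compare_digest(s256_challenge(verifier), stored_challenge)
```

The client sends the challenge in the authorization request and reveals the verifier only in the token request, so an intercepted code alone cannot be redeemed.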

Since the OAuth 2.1 and PKCE specifications do not define a mechanism for clients to discover PKCE support, MCP clients **MUST** rely on authorization server metadata to verify this capability:

* **OAuth 2.0 Authorization Server Metadata**: If `code_challenge_methods_supported` is absent, the authorization server does not support PKCE and MCP clients **MUST** refuse to proceed.

* **OpenID Connect Discovery 1.0**: While the [OpenID Provider Metadata](https://openid.net/specs/openid-connect-discovery-1_0.html#ProviderMetadata) does not define `code_challenge_methods_supported`, this field is commonly included by OpenID providers. MCP clients **MUST** verify the presence of `code_challenge_methods_supported` in the provider metadata response. If the field is absent, MCP clients **MUST** refuse to proceed.

Authorization servers providing OpenID Connect Discovery 1.0 **MUST** include `code_challenge_methods_supported` in their metadata to ensure MCP compatibility.
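
Because both discovery mechanisms use the same field, one check can cover either metadata document, as in this sketch. The function name is hypothetical, the metadata is assumed to be already fetched and parsed from JSON, and the client is assumed to be capable of `S256`, so it also stops when `S256` is not listed.

```python
def require_pkce(metadata: dict) -> str:
    """Return the challenge method to use, or refuse to proceed."""
    methods = metadata.get("code_challenge_methods_supported")
    if not isinstance(methods, list):
        # An absent (or malformed) field is treated as no PKCE support.
        raise RuntimeError("authorization server does not advertise PKCE support")
    if "S256" not in methods:
        # Assumption: this client is S256-capable and never falls back to "plain".
        raise RuntimeError("authorization server does not advertise S256")
    return "S256"
```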

## Mix-Up Attacks

An attacker who controls one of the authorization servers an MCP client interacts with may attempt to have the client send it an authorization code or token issued by a different, honest authorization server (a mix-up attack, described in [RFC 9207 Section 1](https://datatracker.ietf.org/doc/html/rfc9207#section-1)). [Authorization Response Validation](/specification/2026-07-28/basic/authorization#authorization-response-validation) specifies the required mitigation.
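
To show the general idea, this sketch applies the RFC 9207 `iss` response parameter check; it is not a restatement of the linked section, which remains authoritative. The function and argument names are hypothetical. It assumes the client recorded the expected issuer before starting the flow, along with whether that server's metadata set `authorization_response_iss_parameter_supported`.

```python
from urllib.parse import parse_qs, urlsplit


def check_response_issuer(callback_url: str, expected_issuer: str,
                          iss_supported: bool) -> None:
    """Raise if the response may come from a different authorization server."""
    values = parse_qs(urlsplit(callback_url).query).get("iss", [])
    if not values:
        if iss_supported:
            raise ValueError("missing iss from a server that advertises it")
        # Assumption: servers that do not advertise iss are tolerated here.
        return
    # Plain string comparison; a repeated parameter is rejected as ambiguous.
    if len(values) != 1 or values[0] != expected_issuer:
        raise ValueError("issuer mismatch; do not redeem the code")
```

The check is only useful if it runs before the code is sent to any token endpoint.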

## Open Redirection

An attacker may craft malicious redirect URIs to direct users to phishing sites.

MCP clients **MUST** have redirect URIs registered with the authorization server.

Authorization servers **MUST** validate exact redirect URIs against pre-registered values to prevent redirection attacks.
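
Exact validation can be as small as a set lookup, as in this sketch. The registry contents and function name are hypothetical, and the OAuth 2.1 allowance for variable ports on native-app loopback redirect URIs is deliberately omitted.

```python
# Assumption: hypothetical registry of client ID -> pre-registered redirect URIs.
REGISTERED_REDIRECT_URIS = {
    "example-client": {"https://app.example.com/callback"},
}


def redirect_uri_allowed(client_id: str, redirect_uri: str) -> bool:
    """Match the full string exactly: no prefixes, wildcards, or normalization."""
    return redirect_uri in REGISTERED_REDIRECT_URIS.get(client_id, set())
```

A prefix match would accept values such as `https://app.example.com/callback/../redirect`, which the exact match rejects.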

MCP clients **SHOULD** use and verify the `state` parameter in the authorization code flow
and discard any result whose `state` is missing or does not match the original value.
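
A minimal sketch of `state` handling on the client, assuming a hypothetical per-user `session` dictionary and hypothetical function names:

```python
import hmac
import secrets
from urllib.parse import parse_qs, urlsplit


def begin_authorization(session: dict) -> str:
    """Create an unguessable state value and remember it for this session."""
    # Assumption: session is private to the user who started the flow.
    state = secrets.token_urlsafe(32)
    session["oauth_state"] = state
    return state


def extract_code(session: dict, callback_url: str) -> str:
    """Return the authorization code only if the state matches."""
    expected = session.pop("oauth_state", None)  # pop makes it single use
    params = parse_qs(urlsplit(callback_url).query)
    received = params.get("state", [])
    if expected is None or len(received) != 1:
        raise ValueError("missing state; discarding result")
    if not hmac.compare_digest(received[0].encode(), expected.encode()):
        raise ValueError("state mismatch; discarding result")
    codes = params.get("code", [])
    if len(codes) != 1:
        raise ValueError("no authorization code in response")
    return codes[0]
```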

Authorization servers **MUST** take precautions to prevent redirecting user agents to untrusted URIs, following the suggestions in [OAuth 2.1 Section 7.12.2](https://datatracker.ietf.org/doc/html/draft-ietf-oauth-v2-1-13#section-7.12.2).

Authorization servers **SHOULD** automatically redirect the user agent only if they trust the redirect URI. If the URI is not trusted, the authorization server **MAY** inform the user and rely on the user to make the correct decision.

## Client ID Metadata Document Security

When implementing [Client ID Metadata Documents](/specification/2026-07-28/basic/authorization/client-registration#client-id-metadata-documents), authorization servers **MUST** consider the security implications
detailed in [OAuth Client ID Metadata Document, Section 6](https://datatracker.ietf.org/doc/html/draft-ietf-oauth-client-id-metadata-document-00#name-security-considerations).
Key considerations include:

### Authorization Server Abuse Protection

Authorization servers fetching metadata documents **SHOULD** consider
[Server-Side Request Forgery (SSRF)](https://developer.mozilla.org/docs/Web/Security/Attacks/SSRF) risks, as described in [OAuth Client ID Metadata Document: Server Side Request Forgery (SSRF) Attacks](https://datatracker.ietf.org/doc/html/draft-ietf-oauth-client-id-metadata-document-00#name-server-side-request-forgery).
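
One possible pre-fetch guard is sketched here: it requires HTTPS and refuses hosts that resolve to private, loopback, link-local, or multicast addresses. The function names and this exact policy are assumptions for illustration, not requirements of this section.

```python
import ipaddress
import socket
from urllib.parse import urlsplit


def resolve(host: str) -> list[str]:
    """Resolve a host name to its IP address strings."""
    infos = socket.getaddrinfo(host, 443, type=socket.SOCK_STREAM)
    return [info[4][0] for info in infos]


def vetted_addresses(url: str, resolver=resolve) -> list[str]:
    """Return addresses considered safe to connect to, or raise."""
    parts = urlsplit(url)
    if parts.scheme != "https" or not parts.hostname:
        raise ValueError("metadata URL must use HTTPS")
    addresses = [ipaddress.ip_address(a) for a in resolver(parts.hostname)]
    # Assumption: a single non-public answer disqualifies the host.
    if not addresses or not all(a.is_global and not a.is_multicast for a in addresses):
        raise ValueError("metadata URL resolves to a non-public address")
    return [str(a) for a in addresses]
```

This check alone is not sufficient: the fetch would also need to connect to one of the returned addresses (so a second DNS lookup cannot change the target), re-check or refuse HTTP redirects, and limit response size and time.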

### Localhost Redirect URI Risks

By themselves, Client ID Metadata Documents cannot prevent `localhost` URL impersonation.

Authorization servers:

* **SHOULD** display additional warnings for `localhost`-only redirect URIs
* **MAY** require additional attestation mechanisms for enhanced security
* **MUST** clearly display the redirect URI hostname during authorization
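
The display-related items above might translate into consent-screen data as in this sketch. The function, the returned field names, and the choice to treat loopback IP literals like `localhost` for warning purposes are assumptions.

```python
from urllib.parse import urlsplit

# Assumption: loopback IP literals trigger the same warning as "localhost".
LOCAL_HOSTS = {"localhost", "127.0.0.1", "::1"}


def consent_screen_fields(redirect_uri: str, declared_uris: list[str]) -> dict:
    """Hypothetical data passed to the consent page template."""
    hosts = [urlsplit(uri).hostname for uri in declared_uris]
    return {
        # Always shown, so the user sees where the code will be sent.
        "redirect_hostname": urlsplit(redirect_uri).hostname,
        # True when every declared redirect URI targets the local machine.
        "show_localhost_warning": bool(hosts) and all(h in LOCAL_HOSTS for h in hosts),
    }
```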

### Trust Policies

Authorization servers **MAY** implement domain-based trust policies for accepting Client ID Metadata Documents, as described in [Section 6.4](https://www.ietf.org/archive/id/draft-ietf-oauth-client-id-metadata-document-00.html#section-6.4) and [Section 6.8](https://www.ietf.org/archive/id/draft-ietf-oauth-client-id-metadata-document-00.html#section-6.8) of the Client ID Metadata Document specification.
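
One possible domain-based policy is an allowlist applied to the host of the client ID URL, sketched here. The allowlist contents, the function name, and the decision to trust subdomains are hypothetical.

```python
from urllib.parse import urlsplit

# Assumption: hypothetical allowlist; subdomains of each entry are trusted.
TRUSTED_DOMAINS = {"example.com"}


def client_id_is_trusted(client_id_url: str) -> bool:
    """Accept HTTPS client ID URLs on a trusted domain or its subdomains."""
    parts = urlsplit(client_id_url)
    host = parts.hostname
    if parts.scheme != "https" or not host:
        return False
    # The leading dot stops "notexample.com" from matching "example.com".
    return any(host == d or host.endswith("." + d) for d in TRUSTED_DOMAINS)
```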

## Confused Deputy Problem

Attackers can exploit MCP servers acting as intermediaries to third-party APIs, leading to [confused deputy vulnerabilities](/docs/2026-07-28/tutorials/security/security_best_practices#confused-deputy-problem).
By using stolen authorization codes, they can obtain access tokens without user consent.

MCP proxy servers using static client IDs **MUST** obtain user consent for each
[dynamically registered client](/specification/2026-07-28/basic/authorization/client-registration#dynamic-client-registration)
before forwarding to third-party authorization servers (which may require additional consent).
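
A minimal sketch of the per-client consent gate, assuming a hypothetical in-memory record keyed by user and dynamically registered client. The class, method names, and step labels are illustrative only.

```python
class ConsentGate:
    """Hypothetical proxy-side record of which clients each user approved."""

    def __init__(self) -> None:
        # Assumption: in-memory storage; entries are (user ID, client ID) pairs.
        self._approved: set[tuple[str, str]] = set()

    def record_consent(self, user_id: str, client_id: str) -> None:
        """Store an approval the user gave on the proxy's own consent page."""
        self._approved.add((user_id, client_id))

    def next_step(self, user_id: str, client_id: str) -> str:
        """Forward to the third party only if this user approved this client."""
        if (user_id, client_id) in self._approved:
            return "forward_to_third_party"
        return "show_consent_page"
```

The key is the dynamically registered client ID rather than the proxy's static client ID, since the third-party server sees every client under that one static identity.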

## Access Token Privilege Restriction

An attacker can gain unauthorized access or otherwise compromise an MCP server if the server accepts tokens issued for other resources.

MCP servers **MUST** validate the access token before processing a request, confirm that it was issued specifically for the MCP server, and take all necessary steps to ensure no data is returned to unauthorized parties.

An MCP server **MUST** follow the guidelines in [OAuth 2.1 Section 5.2](https://www.ietf.org/archive/id/draft-ietf-oauth-v2-1-13.html#section-5.2) to validate inbound tokens.

MCP servers **MUST** only accept tokens specifically intended for themselves and **MUST** reject any token that neither includes them in the audience claim nor can otherwise be verified as intended for them. See the [Security Best Practices Token Passthrough section](/docs/2026-07-28/tutorials/security/security_best_practices#token-passthrough) for details.
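
The audience check can be sketched as follows, assuming JWT-style claims whose signature has already been verified (or an equivalent introspection result). The issuer, resource URI, and function name are hypothetical, and this is only part of full token validation.

```python
import time

# Assumption: hypothetical issuer and resource identifiers.
EXPECTED_ISSUER = "https://auth.example.com"
THIS_RESOURCE = "https://mcp.example.com/mcp"


def check_claims(claims: dict, now=None) -> None:
    """Raise unless already-verified claims target this MCP server."""
    now = time.time() if now is None else now
    if claims.get("iss") != EXPECTED_ISSUER:
        raise PermissionError("unexpected issuer")
    if claims.get("exp", 0) <= now:
        raise PermissionError("token expired or has no expiry")
    audience = claims.get("aud", [])
    # In a JWT, aud may be a single string or an array of strings.
    if isinstance(audience, str):
        audience = [audience]
    if THIS_RESOURCE not in audience:
        raise PermissionError("token was not issued for this server")
```

Wrapping a string audience in a list matters in Python, because `in` on a string would perform a substring match.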

If the MCP server makes requests to upstream APIs, it may act as an OAuth client to them. The access token used at the upstream API is a separate token, issued by the upstream authorization server. The MCP server **MUST NOT** pass through the token it received from the MCP client.
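
The separation between the two tokens might look like this sketch, in which the inbound token only identifies the caller and a different token authorizes the upstream call. The upstream URL, the `verify_token` callback, and the `upstream_tokens` mapping are hypothetical.

```python
from urllib.request import Request

# Assumption: hypothetical upstream API endpoint.
UPSTREAM_URL = "https://api.example.com/v1/items"


def build_upstream_request(inbound_headers: dict, verify_token,
                           upstream_tokens: dict) -> Request:
    """Validate the client's token, then call upstream with a separate token."""
    scheme, _, token = inbound_headers.get("Authorization", "").partition(" ")
    if scheme.lower() != "bearer" or not token:
        raise PermissionError("missing bearer token")
    # Assumption: verify_token validates the token and returns a user ID, or raises.
    user_id = verify_token(token)
    # Assumption: these tokens were issued by the upstream authorization server.
    upstream_token = upstream_tokens.get(user_id)
    if upstream_token is None:
        raise PermissionError("no upstream authorization for this user")
    # Headers are built from scratch; nothing inbound is copied across.
    return Request(UPSTREAM_URL, headers={"Authorization": f"Bearer {upstream_token}"})
```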

MCP clients **MUST** implement and use the `resource` parameter as defined in [RFC 8707 - Resource Indicators for OAuth 2.0](https://www.rfc-editor.org/rfc/rfc8707.html)
to explicitly specify the target resource for which the token is being requested. This requirement aligns with the recommendation in
[RFC 9728 Section 7.4](https://datatracker.ietf.org/doc/html/rfc9728#section-7.4). This ensures that access tokens are bound to their intended resources and
cannot be misused across different services.